# HubSpot CRM API — Endpoint Reference

Request setup (bearer header, `hsapi()` helper) and the v3/v4 → date-based version timeline are in
`../SKILL.md`, section Request setup. Don't mix `v3`/`v4` and date-based path forms in one workflow.

Official docs: `https://developers.hubspot.com/docs/api-reference/latest/crm/understanding-the-crm`.

## Table of contents

- [Object CRUD (v3)](#object-crud-v3)
- [Search](#search)
- [Batch](#batch)
- [Default properties per object type](#default-properties-per-object-type)
- [Associations (v4)](#associations-v4)
- [Built-in association type IDs](#built-in-association-type-ids)
- [Properties API](#properties-api)
- [Pipelines](#pipelines)
- [Owners](#owners)
- [Custom object schemas](#custom-object-schemas)
- [Lists](#lists)
- [Engagements](#engagements)

---

## Object CRUD (v3)

Same shape for `contacts`, `companies`, `deals`, `tickets`, `products`, `line_items`, `quotes`,
`calls`, `emails`, `meetings`, `notes`, `tasks`, `communications`, `feedback_submissions`, `leads`,
`goals`, `orders`, `carts`, and any custom object (`2-<n>` or `p_<name>`).

- **`GET /crm/v3/objects/{type}`** — List. Params: `limit` (≤100), `after`, `properties` (comma-sep), `propertiesWithHistory`, `associations` (comma-sep of object types), `archived`.
- **`POST /crm/v3/objects/{type}`** — Create. Body: `{properties, associations?}`.
- **`GET /crm/v3/objects/{type}/{id}`** — Read one. Params: `properties`, `propertiesWithHistory`, `associations`, `archived`, `idProperty`.
- **`PATCH /crm/v3/objects/{type}/{id}`** — Update. Body: `{properties}`. Param: `idProperty`.
- **`DELETE /crm/v3/objects/{type}/{id}`** — Archive (soft-delete, ~90 days in recycle bin).
- **`POST /crm/v3/objects/{type}/merge`** — Merge two records. Body: `{primaryObjectId, objectIdToMerge}`.
- **`POST /crm/v3/objects/{type}/gdpr-delete`** — Permanent GDPR delete. Body: `{objectId}` or `{idProperty, objectId}`. Irreversible.
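
The list endpoint returns at most 100 records per call, so reading everything means following the
`after` cursor. A minimal sketch, assuming a hypothetical `get(path)` transport that returns parsed
JSON, and a response shaped like `{results, paging: {next: {after}}}`:

```python
from typing import Callable, Iterator
from urllib.parse import urlencode


def list_all(get: Callable[[str], dict], object_type: str, properties: list) -> Iterator[dict]:
    """Yield every record of object_type. `get` is a hypothetical HTTP helper."""
    params = {"limit": 100, "properties": ",".join(properties)}
    while True:
        page = get(f"/crm/v3/objects/{object_type}?{urlencode(params)}")
        yield from page["results"]
        # Assumption: the cursor is at paging.next.after and is absent on the last page.
        after = page.get("paging", {}).get("next", {}).get("after")
        if after is None:
            return
        params["after"] = after


# Two made-up pages stand in for real HTTP responses.
pages = iter([
    {"results": [{"id": "1"}], "paging": {"next": {"after": "1"}}},
    {"results": [{"id": "2"}]},
])
ids = [r["id"] for r in list_all(lambda path: next(pages), "contacts", ["email"])]
```

A generator keeps only one page in memory and lets the caller stop early.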

**Object type IDs** (interchangeable with names in the URL): contacts `0-1`, companies `0-2`, deals
`0-3`, tickets `0-5`, products `0-7`, line_items `0-8`, quotes `0-14`, calls `0-48`, emails `0-49`,
meetings `0-47`, notes `0-46`, tasks `0-27`, communications `0-18`, feedback_submissions `0-19`,
leads `0-136`.

## Search

- **`POST /crm/v3/objects/{type}/search`** — Body: `{filterGroups?, sorts?, query?, properties?, limit? (≤200), after?}`. `sorts` is an array holding one `{propertyName, direction}` entry.

AND/OR semantics, the 5/6/18 filter caps, the 10,000-result ceiling, and the eventual-consistency
caveat are in `../SKILL.md`, operation 6 (Search records).

Filter operators (date values are ISO-8601 or epoch millis):

- `EQ`, `NEQ`, `LT`, `LTE`, `GT`, `GTE`
- `BETWEEN` (`value` + `highValue`)
- `IN` / `NOT_IN` (`values: [...]`; for string properties the values **must be lowercase** or they silently match nothing)
- `HAS_PROPERTY`, `NOT_HAS_PROPERTY`
- `CONTAINS_TOKEN` (whole-word; `*` wildcard prefix/suffix), `NOT_CONTAINS_TOKEN`
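
`IN` and `BETWEEN` take different value keys, which is easy to get wrong. A minimal sketch of a
contacts search body, assuming each filter is `{propertyName, operator, ...}` inside
`filterGroups[].filters`; the helper names and filter values are hypothetical:

```python
from datetime import datetime, timezone


def in_filter(name: str, values: list) -> dict:
    """IN filter for a string property; values are lowercased so they can match."""
    return {"propertyName": name, "operator": "IN", "values": [v.lower() for v in values]}


def between_dates(name: str, low: datetime, high: datetime) -> dict:
    """BETWEEN filter with both bounds sent as epoch-millisecond strings."""
    return {
        "propertyName": name,
        "operator": "BETWEEN",
        "value": str(int(low.timestamp() * 1000)),
        "highValue": str(int(high.timestamp() * 1000)),
    }


# Assumption: filters nest under filterGroups[].filters. Cities and dates are made up.
body = {
    "filterGroups": [{"filters": [
        in_filter("city", ["Berlin", "Paris"]),
        between_dates(
            "createdate",
            datetime(2024, 1, 1, tzinfo=timezone.utc),
            datetime(2024, 1, 2, tzinfo=timezone.utc),
        ),
    ]}],
    "sorts": [{"propertyName": "createdate", "direction": "DESCENDING"}],
    "properties": ["email", "city"],
    "limit": 200,
}
```

The lowercase rule is stated for string properties only, so don't reuse `in_filter` for other types.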

Default searchable properties for `query`:

- **contacts** → `firstname`, `lastname`, `email`, `phone`, `hs_additional_emails`, `fax`, `mobilephone`, `company`, `hs_marketable_until_renewal`
- **companies** → `name`, `domain`, `website`, `phone`
- **deals** → `dealname`, `pipeline`, `dealstage`, `description`, `dealtype`
- **tickets** → `subject`, `content`, `hs_pipeline_stage`, `hs_ticket_category`, `hs_ticket_id`

## Batch

All under `/crm/v3/objects/{type}/batch/`. Each call's success/failure is per-input — read `status`
and `errors` in the response.

- **`POST batch/read`** (max 100 inputs) — Body: `{inputs:[{id}], properties, propertiesWithHistory?, idProperty?}`.
- **`POST batch/create`** (max 100 inputs) — Body: `{inputs:[{properties, associations?}]}`.
- **`POST batch/update`** (max 100 inputs) — Body: `{inputs:[{id, properties, idProperty?}]}`.
- **`POST batch/upsert`** (max 100 inputs) — Body: `{inputs:[{idProperty, id, properties}]}`. Create-or-update keyed on a unique property.
- **`POST batch/archive`** (max 100 inputs) — Body: `{inputs:[{id}]}`.
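
Larger workloads have to be split into chunks of 100, with `errors` collected from every response. A
minimal upsert sketch, assuming a hypothetical `post(path, body)` transport that returns parsed JSON
and that `errors` may be missing when nothing failed:

```python
from typing import Callable

MAX_INPUTS = 100  # per-call limit for the batch endpoints


def upsert_all(post: Callable[[str, dict], dict], object_type: str,
               records: list, id_property: str) -> list:
    """Upsert records in chunks and return all reported errors. `post` is hypothetical."""
    errors = []
    for start in range(0, len(records), MAX_INPUTS):
        inputs = [
            {
                "idProperty": id_property,
                "id": record[id_property],  # the unique value the upsert is keyed on
                "properties": {k: v for k, v in record.items() if k != id_property},
            }
            for record in records[start:start + MAX_INPUTS]
        ]
        response = post(f"/crm/v3/objects/{object_type}/batch/upsert", {"inputs": inputs})
        # Assumption: `errors` is omitted when every input succeeded.
        errors.extend(response.get("errors", []))
    return errors


sizes = []


def fake_post(path: str, body: dict) -> dict:
    """Stand-in transport that only records how many inputs each call carried."""
    sizes.append(len(body["inputs"]))
    return {"status": "COMPLETE"}


contacts = [{"email": f"user{i}@example.com", "city": "Berlin"} for i in range(250)]
failed = upsert_all(fake_post, "contacts", contacts, "email")
```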

## Default properties per object type

Properties returned when you don't pass `properties=`. Use these as a starting point; always pass
`properties=` explicitly in real usage.

- **contacts** — Always returned: `hs_object_id`, `createdate`, `lastmodifieddate`, `email`, `firstname`, `lastname`. Notable others to request: `phone`, `company`, `jobtitle`, `lifecyclestage`, `hs_lead_status`, `hubspot_owner_id`, `hs_analytics_source`, `city`, `state`, `country`
- **companies** — Always returned: `hs_object_id`, `createdate`, `hs_lastmodifieddate`, `name`, `domain`. Notable others to request: `industry`, `numberofemployees`, `annualrevenue`, `city`, `state`, `country`, `hubspot_owner_id`, `lifecyclestage`, `type`
- **deals** — Always returned: `hs_object_id`, `createdate`, `hs_lastmodifieddate`, `dealname`, `amount`, `closedate`, `pipeline`, `dealstage`. Notable others to request: `dealtype`, `hubspot_owner_id`, `hs_deal_stage_probability`, `hs_forecast_amount`, `hs_is_closed`, `hs_is_closed_won`
- **tickets** — Always returned: `hs_object_id`, `createdate`, `hs_lastmodifieddate`, `subject`, `content`, `hs_pipeline`, `hs_pipeline_stage`, `hs_ticket_priority`. Notable others to request: `hs_ticket_category`, `hubspot_owner_id`, `source_type`, `hs_resolution`, `closed_date`
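
To request properties beyond the defaults, list them in the query string. A minimal sketch that
builds the read path, optionally looking the record up by `idProperty`; the `read_path` helper and
the email address are hypothetical:

```python
from typing import Optional
from urllib.parse import quote, urlencode


def read_path(object_type: str, record_id: str, properties: list,
              id_property: Optional[str] = None) -> str:
    """Hypothetical helper: path for GET /crm/v3/objects/{type}/{id}."""
    params = {"properties": ",".join(properties)}  # comma-separated property names
    if id_property:
        params["idProperty"] = id_property  # treat record_id as this property's value
    query = urlencode(params, safe=",")  # keep commas readable
    return f"/crm/v3/objects/{object_type}/{quote(record_id, safe='')}?{query}"


# Made-up email address.
path = read_path("contacts", "ada@example.com", ["email", "lifecyclestage"], id_property="email")
```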

## Associations (v4)

- **`GET /crm/v4/objects/{from}/{id}/associations/{to}`** — List associated record IDs + types. Params: `limit`, `after`.
- **`PUT /crm/v4/objects/{from}/{fromId}/associations/{to}/{toId}`** — Associate. Body: `[{associationCategory, associationTypeId}]`. Idempotent.
- **`PUT /crm/v4/objects/{from}/{fromId}/associations/default/{to}/{toId}`** — Associate with the default (unlabeled) type. No body.
- **`DELETE /crm/v4/objects/{from}/{fromId}/associations/{to}/{toId}`** — Remove all associations between the two records.
- **`GET /crm/v4/associations/{from}/{to}/labels`** — Discover type IDs and labels between two object types.
- **`POST / PUT / DELETE /crm/v4/associations/{from}/{to}/labels`** — Create / rename / delete a custom label.
- **`POST /crm/v4/associations/{from}/{to}/batch/read`** — Body: `{inputs:[{id}]}`. Max 1000.
- **`POST /crm/v4/associations/{from}/{to}/batch/create`** — Body: `{inputs:[{from:{id}, to:{id}, types:[...]}]}`. Max 2000.
- **`POST /crm/v4/associations/{from}/{to}/batch/archive`** — Body: `{inputs:[{from:{id}, to:[{id}]}]}`.

`associationCategory` is `HUBSPOT_DEFINED` for built-in types, `USER_DEFINED` for custom labels.
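
The two `PUT` forms differ in both path and body. A minimal sketch that picks between them and
returns `(method, path, body)`; the helper names and record IDs are hypothetical:

```python
from typing import Optional


def association_type(type_id: int, custom: bool = False) -> dict:
    """One entry of the PUT body: built-in by default, custom label if custom=True."""
    category = "USER_DEFINED" if custom else "HUBSPOT_DEFINED"
    return {"associationCategory": category, "associationTypeId": type_id}


def associate(from_type: str, from_id: str, to_type: str, to_id: str,
              types: Optional[list] = None) -> tuple:
    """Hypothetical helper: describe the request that links two records."""
    base = f"/crm/v4/objects/{from_type}/{from_id}/associations"
    if not types:
        # Default (unlabeled) association: `default` path segment, no body.
        return "PUT", f"{base}/default/{to_type}/{to_id}", None
    # Typed association: the body is a bare JSON array, not an object.
    return "PUT", f"{base}/{to_type}/{to_id}", types


# Made-up record IDs; 3 is the built-in deal → contact type.
typed = associate("deals", "101", "contacts", "202", [association_type(3)])
default = associate("deals", "101", "contacts", "202")
```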

## Built-in association type IDs

The IDs are directional — `contact_to_company` ≠ `company_to_contact`. This list covers the common
pairs, but **when in doubt, discover the IDs live** from
`GET /crm/v4/associations/{from}/{to}/labels` — a stale or misremembered ID silently links the wrong
records, and the account may also define custom labels not listed here.

- **contact → company (primary)** — 1
- **company → contact (primary)** — 2
- **contact → company** — 279
- **company → contact** — 280
- **deal → contact** — 3
- **contact → deal** — 4
- **deal → company (primary)** — 5
- **company → deal (primary)** — 6
- **deal → company** — 341
- **company → deal** — 342
- **ticket → contact** — 16
- **contact → ticket** — 15
- **ticket → company (primary)** — 26
- **company → ticket (primary)** — 25
- **ticket → company** — 339
- **company → ticket** — 340
- **ticket → deal** — 28
- **deal → ticket** — 27
- **deal → line_item** — 19
- **line_item → deal** — 20
- **quote → deal** — 64
- **deal → quote** — 63
- **call → contact** — 194
- **note → contact** — 202
- **task → contact** — 204
- **meeting → contact** — 200
- **email → contact** — 198
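
Resolving the ID from the labels endpoint avoids hard-coding these numbers. A minimal sketch,
assuming the response looks like `{results: [{category, typeId, label}]}` with a null `label` for
the unlabeled type; the helper name and the custom label in the sample are hypothetical:

```python
from typing import Optional


def find_type(labels_response: dict, label: Optional[str]) -> dict:
    """Return the association-type entry for `label` (None means the unlabeled type)."""
    # Assumption: each result carries category, typeId, and label.
    for entry in labels_response["results"]:
        if entry.get("label") == label:
            return {
                "associationCategory": entry["category"],
                "associationTypeId": entry["typeId"],
            }
    raise LookupError(f"no association type labeled {label!r}")


# Sample contacts → companies response; the USER_DEFINED row is made up.
sample = {"results": [
    {"category": "HUBSPOT_DEFINED", "typeId": 1, "label": "Primary"},
    {"category": "HUBSPOT_DEFINED", "typeId": 279, "label": None},
    {"category": "USER_DEFINED", "typeId": 17, "label": "Billing contact"},
]}
unlabeled = find_type(sample, None)
billing = find_type(sample, "Billing contact")
```

Raising on a missing label is safer than falling back to a guessed ID.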

## Properties API

- **`GET /crm/v3/properties/{type}`** — All properties for an object type. Param: `archived`.
- **`GET /crm/v3/properties/{type}/{name}`** — One property's full definition (incl. `options[]`).
- **`POST /crm/v3/properties/{type}`** — Create a custom property. Body: `{name, label, type, fieldType, groupName, options?}`.
- **`PATCH /crm/v3/properties/{type}/{name}`** — Update.
- **`GET / POST /crm/v3/properties/{type}/groups`** — Property groups.
- **`POST /crm/v3/properties/{type}/batch/read`** — Body: `{inputs:[{name}]}`.

Property `type` ∈ `string`, `number`, `date`, `datetime`, `enumeration`, `bool`, `phone_number`.
`fieldType` ∈ `text`, `textarea`, `number`, `date`, `select`, `radio`, `checkbox`,
`booleancheckbox`, `file`, `html`, `phonenumber`, `calculation_equation`.
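
`type` sets how the value is stored and `fieldType` sets the input control. A minimal sketch of a
create body for a dropdown, assuming options take `{label, value, displayOrder}` and that the
`contactinformation` group exists (check the groups endpoint); the property itself is hypothetical:

```python
def dropdown_property(name: str, label: str, group: str, choices: list) -> dict:
    """Hypothetical helper: body for POST /crm/v3/properties/{type}."""
    return {
        "name": name,
        "label": label,
        "type": "enumeration",  # stored as one of a fixed set of values
        "fieldType": "select",  # rendered as a single-choice dropdown
        "groupName": group,
        # Assumption: options use label, value, and displayOrder.
        "options": [
            {"label": choice, "value": choice.lower().replace(" ", "_"), "displayOrder": i}
            for i, choice in enumerate(choices)
        ],
    }


# Made-up property; the group name is an assumption.
body = dropdown_property("support_tier", "Support tier", "contactinformation",
                         ["Basic", "Priority Plus"])
```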

## Pipelines

- **`GET /crm/v3/pipelines/{type}`** — All pipelines + stages. `{type}` is `deals` or `tickets`.
- **`GET / PATCH / DELETE /crm/v3/pipelines/{type}/{id}`** — One pipeline.
- **`POST /crm/v3/pipelines/{type}`** — Create. Body: `{label, displayOrder, stages}`.
- **`GET / POST /crm/v3/pipelines/{type}/{id}/stages`** — Stages.
- **`GET / PATCH / DELETE /crm/v3/pipelines/{type}/{id}/stages/{stageId}`** — One stage.

Stage objects have `id`, `label`, `displayOrder`, and `metadata` (`{probability}` for deals;
`{ticketState}`, either `OPEN` or `CLOSED`, for tickets). Write the stage's `id`, not its `label`,
into the record's `dealstage` / `hs_pipeline_stage` property.
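
Moving a deal by stage name therefore needs a label-to-ID lookup first. A minimal sketch, assuming
`GET /crm/v3/pipelines/deals` returns `{results: [{id, label, stages}]}`; the helper name, labels,
and IDs are hypothetical:

```python
def move_deal_body(pipelines_response: dict, pipeline_label: str, stage_label: str) -> dict:
    """Return a PATCH body that sets `pipeline` and `dealstage` by ID."""
    # Assumption: pipelines are under `results`, each with a `stages` array.
    for pipeline in pipelines_response["results"]:
        if pipeline["label"] != pipeline_label:
            continue  # stage labels can repeat, so match the pipeline first
        for stage in pipeline["stages"]:
            if stage["label"] == stage_label:
                return {"properties": {"pipeline": pipeline["id"], "dealstage": stage["id"]}}
    raise LookupError(f"no stage {stage_label!r} in pipeline {pipeline_label!r}")


# Made-up pipelines that share a stage label.
sample = {"results": [
    {"id": "10", "label": "New business", "stages": [{"id": "11", "label": "Won"}]},
    {"id": "20", "label": "Renewals", "stages": [{"id": "21", "label": "Won"}]},
]}
body = move_deal_body(sample, "Renewals", "Won")
```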

## Owners

- **`GET /crm/v3/owners`** — List users who can own records. Params: `email`, `limit`, `after`, `archived`.
- **`GET /crm/v3/owners/{id}`** — One owner. Param: `idProperty` = `id` (default) or `userId`.

Owner `id` (not `userId`) is what you write into `hubspot_owner_id`.
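
Assigning a record by email is a lookup followed by a `PATCH`. A minimal sketch, assuming a
hypothetical `get(path)` transport that returns parsed JSON with owners under `results`; the email
and IDs are made up:

```python
from typing import Callable
from urllib.parse import urlencode


def assign_owner_body(get: Callable[[str], dict], email: str) -> dict:
    """Return a PATCH body that assigns the owner with this email. `get` is hypothetical."""
    # Assumption: matching owners are returned under `results`.
    owners = get(f"/crm/v3/owners?{urlencode({'email': email})}")["results"]
    if not owners:
        raise LookupError(f"no owner with email {email!r}")
    # Use the owner `id`; `userId` is a different identifier.
    return {"properties": {"hubspot_owner_id": owners[0]["id"]}}


# Made-up owner standing in for the HTTP response.
response = {"results": [{"id": "555", "userId": 777, "email": "rep@example.com"}]}
body = assign_owner_body(lambda path: response, "rep@example.com")
```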

## Custom object schemas

- **`GET /crm-object-schemas/v3/schemas`** — List custom object schemas.
- **`GET /crm-object-schemas/v3/schemas/{id}`** — One schema: `objectTypeId` (`2-<n>`), `fullyQualifiedName` (`p_<name>`), `properties`, `associations`, `primaryDisplayProperty`, `requiredProperties`.
- **`POST /crm-object-schemas/v3/schemas`** — Create.
- **`PATCH / DELETE /crm-object-schemas/v3/schemas/{id}`** — Update / delete.

Once the schema is defined, use the generic object endpoints for its records:
`/crm/v3/objects/{objectTypeId}` or `/crm/v3/objects/p_{name}`.
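
To go from a schema name to its records path, look up `objectTypeId` in the schema list. A minimal
sketch, assuming the list response is `{results: [{name, objectTypeId}]}`; the helper name and the
sample schemas are hypothetical:

```python
def records_path(schemas_response: dict, name: str) -> str:
    """Return the v3 objects path for the custom object called `name`."""
    # Assumption: schemas are under `results` and expose a `name` field.
    by_name = {s["name"]: s["objectTypeId"] for s in schemas_response["results"]}
    if name not in by_name:
        raise LookupError(f"no custom object schema named {name!r}")
    return f"/crm/v3/objects/{by_name[name]}"


# Made-up schemas.
sample = {"results": [
    {"name": "vehicles", "objectTypeId": "2-1001"},
    {"name": "warranties", "objectTypeId": "2-1002"},
]}
path = records_path(sample, "vehicles")
```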

## Lists

Lists (v3) group records such as contacts and companies for marketing segmentation.

- **`POST /crm/v3/lists/search`** — Find lists by name. Body: `{query, offset, count}`.
- **`GET /crm/v3/lists/{listId}`** — List details.
- **`GET /crm/v3/lists/{listId}/memberships`** — Record IDs in the list. Params: `limit`, `after`.
- **`PUT /crm/v3/lists/{listId}/memberships/add`** — Body: `[recordId, ...]`. MANUAL and SNAPSHOT lists only (not DYNAMIC).
- **`PUT /crm/v3/lists/{listId}/memberships/remove`** — Body: `[recordId, ...]`. MANUAL and SNAPSHOT lists only (not DYNAMIC).
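
Since DYNAMIC lists reject membership edits, it helps to check the list type first. A minimal
sketch, assuming `GET /crm/v3/lists/{listId}` returns `{list: {listId, processingType}}`; the helper
name and IDs are hypothetical:

```python
EDITABLE = {"MANUAL", "SNAPSHOT"}  # list types that accept add/remove calls


def add_members(list_response: dict, record_ids: list) -> tuple:
    """Return (method, path, body) for adding records, or raise for non-editable lists."""
    # Assumption: details are wrapped in `list` and the type is in `processingType`.
    details = list_response["list"]
    if details["processingType"] not in EDITABLE:
        raise ValueError(f"cannot edit a {details['processingType']} list")
    path = f"/crm/v3/lists/{details['listId']}/memberships/add"
    return "PUT", path, [str(i) for i in record_ids]  # body is a bare array of IDs


# Made-up list and record IDs.
request = add_members({"list": {"listId": "12", "processingType": "MANUAL"}}, [101, 102])
```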

## Engagements

Calls, emails, meetings, notes, and tasks are CRM objects, so use the generic v3 object endpoints
(`/crm/v3/objects/calls`, `/crm/v3/objects/notes`, etc.). Their key properties:

- **notes** — `hs_note_body`, `hs_timestamp`
- **tasks** — `hs_task_subject`, `hs_task_body`, `hs_task_status` (`NOT_STARTED`/`COMPLETED`/...), `hs_task_priority`, `hs_task_type`, `hs_timestamp`
- **calls** — `hs_call_title`, `hs_call_body`, `hs_call_duration` (ms), `hs_call_direction`, `hs_call_status`, `hs_timestamp`
- **emails** — `hs_email_subject`, `hs_email_text`, `hs_email_html`, `hs_email_direction`, `hs_email_status`, `hs_timestamp`
- **meetings** — `hs_meeting_title`, `hs_meeting_body`, `hs_meeting_start_time`, `hs_meeting_end_time`, `hs_meeting_outcome`, `hs_timestamp`

`hs_timestamp` is required on create (ISO-8601 or epoch ms). Associate the engagement with a
contact, company, or deal through the `associations` array on create, or through the v4 associations
API afterward.
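
Creating and associating a note can be done in one call. A minimal sketch of the body for
`POST /crm/v3/objects/notes`, assuming each `associations` entry is `{to: {id}, types: [...]}`; the
helper name, contact ID, and text are hypothetical:

```python
from datetime import datetime, timezone

NOTE_TO_CONTACT = 202  # built-in note → contact association type ID


def note_body(text: str, contact_id: str, when: datetime) -> dict:
    """Hypothetical helper: a note linked to one contact at creation time."""
    return {
        "properties": {
            "hs_note_body": text,
            "hs_timestamp": str(int(when.timestamp() * 1000)),  # required, epoch ms
        },
        # Assumption: each association entry has the shape {to, types}.
        "associations": [{
            "to": {"id": contact_id},
            "types": [{
                "associationCategory": "HUBSPOT_DEFINED",
                "associationTypeId": NOTE_TO_CONTACT,
            }],
        }],
    }


# Made-up contact ID and text; pass a timezone-aware datetime.
body = note_body("Sent pricing.", "301", datetime(2024, 1, 1, tzinfo=timezone.utc))
```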
